# Discord: Access & Delivery

Discord lets a user DM a bot only if the two share a server. Who can DM your bot therefore depends on where it's installed: in one private server, only that server's members can reach it; in a public community, every member there can open a DM.

The **Public Bot** toggle in the Developer Portal (Bot tab, on by default) controls who can add the bot to new servers. Turn it off and only your own account can install it. This is your first gate, and Discord enforces it, not the plugin's server process.

For DMs that do get through, the default policy is **pairing**. An unknown sender gets a 6-character code in reply and their message is dropped. You run `/discord:access pair <code>` from your assistant session to approve them. Once approved, their messages pass through.
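
A minimal sketch of that handshake, to show which state changes at each step. The helper names are hypothetical; the shape of the `pending` entries follows the `/discord:access` skill.

```python
import time


def start_pairing(
    pending: dict, code: str, sender_id: str, chat_id: str, expires_at: int
) -> str:
    """Hypothetical helper: remember an unknown sender, return the code to reply with."""
    pending[code] = {
        "senderId": sender_id,
        "chatId": chat_id,
        "createdAt": int(time.time() * 1000),
        "expiresAt": expires_at,
    }
    return code


def approve(pending: dict, allow_from: list, code: str) -> bool:
    """Hypothetical helper: roughly what `/discord:access pair <code>` does."""
    entry = pending.get(code)
    if entry is None or entry["expiresAt"] < time.time() * 1000:
        return False
    sender_id = entry["senderId"]
    if sender_id not in allow_from:
        allow_from.append(sender_id)
    del pending[code]  # a code is consumed on use
    return True


pending: dict = {}
allow_from: list = []
expires_at = int(time.time() * 1000) + 60_000  # sample value
code = start_pairing(pending, "a4f91c", "184695080709324800", "<chat-id>", expires_at)
approve(pending, allow_from, code)
print(allow_from)  # ['184695080709324800']
```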

All state lives in `~/.claude/channels/discord/access.json`. The `/discord:access` skill commands edit this file, and the plugin's server process re-reads it on every inbound message, so changes take effect without a restart. Set `DISCORD_ACCESS_MODE=static` to pin the config to what was on disk at boot. Pairing is unavailable in static mode because it requires runtime writes.
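
The difference between the two modes comes down to when the file is read. This sketch assumes hypothetical helpers `read_access` and `make_loader`; the path and the environment variable are the ones documented on this page, and the missing-file defaults are the ones the `/discord:access` skill uses.

```python
import json
import os
from pathlib import Path
from typing import Callable

ACCESS_FILE = Path(os.path.expanduser("~/.claude/channels/discord/access.json"))


def read_access(path: Path) -> dict:
    """Hypothetical helper: parse the file, or fall back to defaults if absent."""
    try:
        return json.loads(path.read_text(encoding="utf-8"))
    except FileNotFoundError:
        return {"dmPolicy": "pairing", "allowFrom": [], "groups": {}, "pending": {}}


def make_loader(path: Path, static: bool) -> Callable[[], dict]:
    """Hypothetical helper: return the function to call per inbound message."""
    if static:
        snapshot = read_access(path)  # read once, at boot
        return lambda: snapshot
    return lambda: read_access(path)  # read again on every call


load_access = make_loader(
    ACCESS_FILE, os.environ.get("DISCORD_ACCESS_MODE") == "static"
)
```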

## At a glance

| Item | Value |
| --- | --- |
| Default policy | `pairing` |
| Sender ID | User snowflake (numeric, e.g. `184695080709324800`) |
| Group key | Channel snowflake (not the guild ID) |
| Config file | `~/.claude/channels/discord/access.json` |

## DM policies

`dmPolicy` controls how DMs from senders not on the allowlist are handled. The exception is `disabled`, which applies to every sender.

| Policy | Behavior |
| --- | --- |
| `pairing` (default) | Reply with a pairing code, drop the message. Approve with `/discord:access pair <code>`. |
| `allowlist` | Drop silently. No reply. Use this once everyone who needs access is already on the list, or if pairing replies would attract spam. |
| `disabled` | Drop everything, including allowlisted users and guild channels. |

```
/discord:access policy allowlist
```
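
The policy table can be read as three ordered checks. A sketch, with `handle_dm` and its return labels as hypothetical names:

```python
def handle_dm(access: dict, sender_id: str) -> str:
    """Hypothetical gate: returns "deliver", "pair", or "drop"."""
    policy = access.get("dmPolicy", "pairing")
    if policy == "disabled":
        return "drop"  # checked first, so allowlisted users are dropped too
    if sender_id in access.get("allowFrom", []):
        return "deliver"
    # Unknown sender: reply with a code under pairing, stay silent under allowlist.
    return "pair" if policy == "pairing" else "drop"


access = {"dmPolicy": "allowlist", "allowFrom": ["184695080709324800"]}
print(handle_dm(access, "184695080709324800"))  # deliver
print(handle_dm(access, "221773638772129792"))  # drop
```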

## User IDs

Discord identifies users by **snowflakes**: permanent numeric IDs like `184695080709324800`. Usernames are mutable; snowflakes aren't. The allowlist stores snowflakes.

Pairing captures the ID automatically. To add someone manually, enable **User Settings → Advanced → Developer Mode** in Discord, then right-click the user and choose **Copy User ID**. To get your own ID, right-click your avatar in the lower-left corner.

```
/discord:access allow 184695080709324800
/discord:access remove 184695080709324800
```
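
Roughly, those two commands edit the `allowFrom` array, where IDs are stored as strings. The helper names in this sketch are hypothetical.

```python
def allow(access: dict, user_id: str) -> None:
    """Hypothetical helper: add a snowflake once."""
    allow_from = access.setdefault("allowFrom", [])
    if user_id not in allow_from:
        allow_from.append(user_id)


def remove(access: dict, user_id: str) -> None:
    """Hypothetical helper: drop a snowflake if present."""
    access["allowFrom"] = [u for u in access.get("allowFrom", []) if u != user_id]


access: dict = {}
allow(access, "184695080709324800")
allow(access, "184695080709324800")  # second call is a no-op
print(access)  # {'allowFrom': ['184695080709324800']}
```

Strings are the safer choice because snowflakes are larger than 2^53, past the range where parsers that read JSON numbers as doubles can represent every integer.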

## Guild channels

Guild channels are off by default. Opt each one in individually, keyed on the **channel** snowflake (not the guild's). Threads inherit their parent channel's opt-in, so they need no separate entry. Find channel IDs the same way as user IDs: enable Developer Mode, right-click the channel, and choose **Copy Channel ID**.

```
/discord:access group add 846209781206941736
```

With the default `requireMention: true`, the bot responds only when it is @mentioned, replied to, or matched by a `mentionPatterns` regex (see Mention detection). Pass `--no-mention` to process every message in the channel, or `--allow id1,id2` to restrict which members can trigger it.

```
/discord:access group add 846209781206941736 --no-mention
/discord:access group add 846209781206941736 --allow 184695080709324800,221773638772129792
/discord:access group rm 846209781206941736
```
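
Taken together, the channel opt-in, thread inheritance, per-channel `allowFrom`, and `requireMention` might combine as in this sketch. The function name, its parameters, and the order of the checks are assumptions.

```python
from typing import Optional


def accept_guild_message(
    access: dict,
    channel_id: str,
    sender_id: str,
    mentioned: bool,
    thread_parent_id: Optional[str] = None,  # hypothetical: set only for threads
) -> bool:
    """Hypothetical gate: True if the message should reach the assistant."""
    if access.get("dmPolicy") == "disabled":
        return False  # `disabled` also covers guild channels
    # Threads are looked up under their parent channel's ID.
    group = access.get("groups", {}).get(thread_parent_id or channel_id)
    if group is None:
        return False  # channel was never opted in
    allow_from = group.get("allowFrom", [])
    if allow_from and sender_id not in allow_from:
        return False  # an empty list means any member
    return mentioned or not group.get("requireMention", True)


access = {"groups": {"846209781206941736": {"requireMention": True, "allowFrom": []}}}
print(accept_guild_message(access, "846209781206941736", "184695080709324800", True))  # True
```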

## Mention detection

In channels with `requireMention: true`, any of the following triggers the bot:

- A structured `@botname` mention (typed via Discord's autocomplete)
- A reply to one of the bot's recent messages
- A match against any regex in `mentionPatterns`

Example regex setup for a nickname trigger:

```
/discord:access set mentionPatterns '["^hey claude\\b", "\\bassistant\\b"]'
```
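
The backslashes are doubled because the value is JSON: `\\b` parses to the regex word boundary `\b`. The sketch below decodes the same value and applies the three triggers. The function and parameter names are hypothetical, and it assumes Python's `re` treats these simple patterns the same way as the plugin's regex engine.

```python
import json
import re
from typing import Optional

# Same JSON value as in the command; decoding turns each "\\b" into "\b".
patterns = json.loads(r'["^hey claude\\b", "\\bassistant\\b"]')


def is_triggered(
    content: str,
    mentions_bot: bool,           # hypothetical: structured @mention present
    replied_to: Optional[str],    # hypothetical: ID of the message replied to
    recent_bot_messages: set,     # hypothetical: IDs the bot sent recently
    mention_patterns: list,
) -> bool:
    """Hypothetical check: any one trigger is enough."""
    if mentions_bot or replied_to in recent_bot_messages:
        return True
    # mentionPatterns are case-insensitive.
    return any(re.search(p, content, re.IGNORECASE) for p in mention_patterns)


print(is_triggered("Hey Claude, status?", False, None, set(), patterns))  # True
print(is_triggered("the assistants left", False, None, set(), patterns))  # False
```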

## Delivery

Configure outbound behavior with `/discord:access set <key> <value>`.

**`ackReaction`** reacts to inbound messages on receipt as a "seen" acknowledgment. Unicode emoji work directly; custom server emoji require the full `<:name:id>` form. To find the ID, right-click the emoji and copy its link; the ID is the number at the end of the URL's path. An empty string disables the reaction.

```
/discord:access set ackReaction 🔨
/discord:access set ackReaction ""
```
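
For a custom emoji, something like the following could build the `<:name:id>` value from a copied link. The helper, the emoji name, the ID, and the exact link format are assumptions for illustration.

```python
from pathlib import PurePosixPath
from urllib.parse import urlparse


def custom_emoji(name: str, link: str) -> str:
    """Hypothetical helper: build `<:name:id>` from a copied emoji link."""
    # Take the last path segment without its extension; the query string is ignored.
    emoji_id = PurePosixPath(urlparse(link).path).stem
    if not emoji_id.isdigit():
        raise ValueError(f"no emoji ID found in {link!r}")
    return f"<:{name}:{emoji_id}>"


# Assumed link shape with a made-up ID.
link = "https://cdn.discordapp.com/emojis/123456789012345678.webp?size=48"
print(custom_emoji("hammer", link))  # <:hammer:123456789012345678>
```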

**`replyToMode`** controls which chunks of a split response are threaded under the inbound message: `first` (default) threads only the first chunk, `all` threads every chunk, and `off` sends all chunks standalone.
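
One way to picture the three modes is as a per-chunk reply target. `reply_targets` and the message ID are hypothetical names used only for this sketch.

```python
from typing import List, Optional


def reply_targets(mode: str, chunk_count: int, inbound_id: str) -> List[Optional[str]]:
    """Hypothetical helper: inbound ID for threaded chunks, None for standalone ones."""
    return [
        inbound_id if mode == "all" or (mode == "first" and i == 0) else None
        for i in range(chunk_count)
    ]


print(reply_targets("first", 3, "m1"))  # ['m1', None, None]
print(reply_targets("all", 3, "m1"))    # ['m1', 'm1', 'm1']
print(reply_targets("off", 3, "m1"))    # [None, None, None]
```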

**`textChunkLimit`** sets the split threshold in characters. The hard ceiling is 2000, because Discord rejects longer messages.

**`chunkMode`** chooses the split strategy: `length` cuts exactly at the limit; `newline` prefers paragraph boundaries.

## Skill reference

| Command | Effect |
| --- | --- |
| `/discord:access` | Print current state: policy, allowlist, pending pairings, enabled channels. |
| `/discord:access pair a4f91c` | Approve pairing code `a4f91c`. Adds the sender to `allowFrom` and sends a confirmation on Discord. |
| `/discord:access deny a4f91c` | Discard a pending code. The sender is not notified. |
| `/discord:access allow 184695080709324800` | Add a user snowflake directly. |
| `/discord:access remove 184695080709324800` | Remove a user snowflake from the allowlist. |
| `/discord:access policy allowlist` | Set `dmPolicy`. Values: `pairing`, `allowlist`, `disabled`. |
| `/discord:access group add 846209781206941736` | Enable a guild channel. Flags: `--no-mention`, `--allow id1,id2`. |
| `/discord:access group rm 846209781206941736` | Disable a guild channel. |
| `/discord:access set ackReaction 🔨` | Set a config key: `ackReaction`, `replyToMode`, `textChunkLimit`, `chunkMode`, `mentionPatterns`. |

## Config file

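The config lives at `~/.claude/channels/discord/access.json`. A missing file is equivalent to the `pairing` policy with empty lists, so the first DM triggers pairing. The comments in this example are annotations; standard JSON does not allow them.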

```jsonc
{
  // Handling for DMs from senders not in allowFrom. "disabled" drops everything.
  "dmPolicy": "pairing",

  // User snowflakes allowed to DM.
  "allowFrom": ["184695080709324800"],

  // Guild channels the bot is active in. Empty object = DM-only.
  "groups": {
    "846209781206941736": {
      // true: respond only to @mentions, replies, and mentionPatterns matches.
      "requireMention": true,
      // Restrict triggers to these senders. Empty = any member (subject to requireMention).
      "allowFrom": []
    }
  },

  // Case-insensitive regexes that count as a mention.
  "mentionPatterns": ["^hey claude\\b"],

  // Reaction on receipt. Empty string disables.
  "ackReaction": "👀",

  // Threading on chunked replies: first | all | off
  "replyToMode": "first",

  // Split threshold. Discord rejects > 2000.
  "textChunkLimit": 2000,

  // length = cut at limit. newline = prefer paragraph boundaries.
  "chunkMode": "newline"
}
```
