# Discord

Connect a Discord bot to your Claude Code session through an MCP server.

When the bot receives a message, the MCP server forwards it to Claude and gives Claude tools to reply to, react to, and edit messages.

## Prerequisites

- [Bun](https://bun.sh): the MCP server runs on Bun. Install it with `curl -fsSL https://bun.sh/install | bash`.
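
A minimal sketch for confirming the install. `check_bun` is a hypothetical helper, not part of the plugin.

```sh
# Hypothetical helper: print Bun's version, or fail if it is not on PATH.
check_bun() {
  if command -v bun >/dev/null 2>&1; then
    bun --version
  else
    echo "bun not found on PATH" >&2
    return 1
  fi
}
```

If `check_bun` fails right after installing, open a new terminal so any `PATH` change takes effect.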

## Quick Setup

> Default pairing flow for a single-user DM bot. See [ACCESS.md](./ACCESS.md) for groups and multi-user setups.

**1. Create a Discord application and bot.**

Go to the [Discord Developer Portal](https://discord.com/developers/applications) and click **New Application**. Give it a name.

Navigate to **Bot** in the sidebar. Give your bot a username.

Scroll down to **Privileged Gateway Intents** and enable **Message Content Intent**. Without it, the bot receives messages with empty content.

**2. Generate a bot token.**

Still on the **Bot** page, scroll up to **Token** and press **Reset Token**. Copy the token now, since it's only shown once. You'll need it in step 5.
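
To check that you copied the token correctly, one option is to ask Discord's REST API who it belongs to. This is a sketch outside the plugin's setup flow: `check_token` is a hypothetical helper, and it assumes `curl` is installed and API version `v10` is available.

```sh
# Hypothetical helper: fetch the bot's own user object using the token in $1.
# Assumption: API version v10. -f makes curl exit non-zero on HTTP errors.
check_token() {
  curl -fsS -H "Authorization: Bot $1" "https://discord.com/api/v10/users/@me"
}
```

A valid token should return JSON describing the bot user; an invalid one should fail with HTTP 401.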

**3. Invite the bot to a server.**

Discord won't let you DM a bot unless you share a server with it.

Navigate to **OAuth2** → **URL Generator**. Select the `bot` scope. Under **Bot Permissions**, enable:

- View Channels
- Send Messages
- Send Messages in Threads
- Read Message History
- Attach Files
- Add Reactions

Integration type: **Guild Install**. Copy the **Generated URL**, open it, and add the bot to any server you're in.
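
The generated URL encodes those six checkboxes as one integer, with one bit per permission. A minimal sketch of that arithmetic, using the bit positions from Discord's permission flags and assuming a shell with 64-bit integers. `invite_url` and `YOUR_APP_ID` are hypothetical names, and the portal's parameter order may differ, so prefer the URL it gives you.

```sh
# Discord permission flags for the six checkboxes (needs 64-bit arithmetic).
add_reactions=$((1 << 6))
view_channels=$((1 << 10))
send_messages=$((1 << 11))
attach_files=$((1 << 15))
read_history=$((1 << 16))
send_in_threads=$((1 << 38))

# OR the bits together into a single permissions value.
perms=$((add_reactions | view_channels | send_messages | attach_files | read_history | send_in_threads))

# Hypothetical helper: $1 is the application ID. integration_type=0 is Guild Install.
invite_url() {
  printf 'https://discord.com/oauth2/authorize?client_id=%s&permissions=%s&integration_type=0&scope=bot\n' "$1" "$perms"
}

echo "$perms"           # prints 274878008384
invite_url YOUR_APP_ID  # placeholder: substitute your own application ID
```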

> DM-only use needs no permissions, but enabling them now saves a trip back to the portal if you add guild channels later.

**4. Install the plugin.**

Commands starting with `/` run inside Claude Code, so run `claude` to start a session first.

Install the plugin:
```
/plugin install discord@claude-plugins-official
```

**5. Give the server the token.**

```
/discord:configure MTIz...
```

This writes `DISCORD_BOT_TOKEN=...` to `~/.claude/channels/discord/.env`. You can also write that file by hand or set the variable in your shell environment. If both are set, the shell variable takes precedence.
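
A minimal sketch of the by-hand route and the precedence rule, assuming a plain unquoted `KEY=value` line in `.env`. `write_token` and `effective_token` are hypothetical helpers that mimic the behavior described here; they are not the server's own code.

```sh
env_file="$HOME/.claude/channels/discord/.env"

# Hypothetical helper: write the token in $1, replacing any existing file contents.
# umask 077 makes a newly created file readable only by you.
write_token() {
  mkdir -p "$(dirname "$env_file")"
  (umask 077 && printf 'DISCORD_BOT_TOKEN=%s\n' "$1" > "$env_file")
}

# Hypothetical helper: a non-empty shell variable wins, otherwise read the file.
# Assumption: the file holds an unquoted KEY=value line.
effective_token() {
  if [ -n "${DISCORD_BOT_TOKEN:-}" ]; then
    printf '%s\n' "$DISCORD_BOT_TOKEN"
  else
    sed -n 's/^DISCORD_BOT_TOKEN=//p' "$env_file"
  fi
}
```

If the bot keeps using an old token after you update the file, check for a leftover `DISCORD_BOT_TOKEN` export in your shell.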

> To run multiple bots on one machine (different tokens, separate allowlists), point `DISCORD_STATE_DIR` at a different directory per instance.
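
One way to set that up, sketched with the launch command from step 6 and assuming the server inherits both variables from the shell that starts `claude`. `run_bot` and the `discord-<name>` directory layout are hypothetical.

```sh
# Hypothetical helper: $1 is an instance name, $2 is that bot's token.
run_bot() {
  state_dir="$HOME/.claude/channels/discord-$1"  # assumed layout, one directory per bot
  mkdir -p "$state_dir"
  # Assumption: the MCP server inherits these variables from the claude process.
  DISCORD_STATE_DIR="$state_dir" DISCORD_BOT_TOKEN="$2" \
    claude --channels plugin:discord@claude-plugins-official
}
```

Run each instance in its own terminal, for example `run_bot work "$WORK_TOKEN"` and `run_bot home "$HOME_TOKEN"` (both variable names are placeholders).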

**6. Relaunch with the channel flag.**

The server won't connect without the `--channels` flag. Exit your session and start a new one:

```sh
claude --channels plugin:discord@claude-plugins-official
```

**7. Pair.**

With the session from the previous step still running, DM your bot on Discord. It replies with a pairing code. If the bot doesn't respond, make sure the session was started with `--channels`. Then run this in your Claude Code session:

```
/discord:access pair <code>
```

Your next DM reaches the assistant.

**8. Lock it down.**

Pairing is only there to capture IDs. Once you're paired, switch the policy to `allowlist` so strangers don't get pairing-code replies. Ask Claude to do it, or run `/discord:access policy allowlist` directly.

## Access control

See **[ACCESS.md](./ACCESS.md)** for DM policies, guild channels, mention detection, delivery config, skill commands, and the `access.json` schema.

Quick reference: IDs are numeric Discord **snowflakes** (to copy one, enable Developer Mode, then right-click → Copy ID). The default policy is `pairing`. Guild channels are opt-in per channel ID.
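
A minimal sketch for catching a username or `#channel` name pasted where an ID belongs. `looks_like_snowflake` is a hypothetical helper; it only checks that the value is all digits, not that the ID exists on Discord.

```sh
# Hypothetical helper: succeed only if $1 is non-empty and all digits.
looks_like_snowflake() {
  case $1 in
    ''|*[!0-9]*) return 1 ;;
    *) return 0 ;;
  esac
}

# Made-up values for illustration.
looks_like_snowflake 123456789012345678 && echo "ok"  # prints ok
looks_like_snowflake "#general" || echo "not an ID"   # prints not an ID
```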

## Tools exposed to the assistant

| Tool | Purpose |
| --- | --- |
| `reply` | Send a message to a channel. Takes `chat_id` + `text`, optionally `reply_to` (message ID) for native threading and `files` (absolute paths) for attachments (max 10 files, 25MB each). Long text is split into chunks automatically; files attach to the first chunk. Returns the sent message ID(s). |
| `react` | Add an emoji reaction to any message by ID. Unicode emoji work directly; custom emoji need `<:name:id>` form. |
| `edit_message` | Edit a message the bot previously sent. Useful for "working…" → result progress updates. Only works on the bot's own messages. |
| `fetch_messages` | Pull recent history from a channel (oldest-first). Capped at 100 per call. Each line includes the message ID so the model can `reply_to` it; messages with attachments are marked `+Natt`. Discord's search API isn't exposed to bots, so this is the only lookback. |
| `download_attachment` | Download all attachments from a specific message by ID to `~/.claude/channels/discord/inbox/`. Returns file paths + metadata. Use when `fetch_messages` shows a message has attachments. |
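
The `files` limits on `reply` can be checked ahead of time. A minimal sketch, assuming 25MB means 25 × 1024 × 1024 bytes; `check_reply_files` is a hypothetical helper, not the server's validation code.

```sh
# Hypothetical helper: check paths against the documented reply limits.
check_reply_files() {
  max_bytes=$((25 * 1024 * 1024))  # assumption: 25MB in binary units
  if [ "$#" -gt 10 ]; then
    echo "too many files: $#" >&2
    return 1
  fi
  for f in "$@"; do
    # Paths must be absolute.
    case $f in
      /*) ;;
      *) echo "not an absolute path: $f" >&2; return 1 ;;
    esac
    if [ ! -f "$f" ]; then
      echo "not a regular file: $f" >&2
      return 1
    fi
    size=$(($(wc -c < "$f")))  # arithmetic expansion drops any padding from wc
    if [ "$size" -gt "$max_bytes" ]; then
      echo "too large: $f" >&2
      return 1
    fi
  done
}
```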

Inbound messages trigger a typing indicator automatically, so Discord shows
"botname is typing…" while the assistant works on a response.

## Attachments

Attachments are **not** downloaded automatically. The `<channel>` notification
lists each attachment's name, type, and size, and the assistant calls
`download_attachment(chat_id, message_id)` only when it needs the file.
Downloads land in `~/.claude/channels/discord/inbox/`.

The same flow applies to attachments on older messages found via
`fetch_messages` (messages with attachments are marked `+Natt`).
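
A minimal sketch of how that marker picks out candidates for `download_attachment`, assuming `N` is the attachment count (so `+2att` would mean two files). `with_attachments` and the sample line format are hypothetical, not real `fetch_messages` output.

```sh
# Hypothetical helper: keep only lines carrying a +Natt marker.
# Assumption: N is a decimal attachment count.
with_attachments() {
  grep -E '\+[0-9]+att'
}

# Made-up history lines for illustration.
printf '%s\n' 'id=111 hello' 'id=222 see the log +2att' | with_attachments
# prints: id=222 see the log +2att
```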
