---
name: configure
description: Set up the Discord channel — save the bot token and review access policy. Use when the user pastes a Discord bot token, asks to configure Discord, asks "how do I set this up" or "who can reach me," or wants to check channel status.
user-invocable: true
allowed-tools:
  - Read
  - Write
  - Bash(ls *)
  - Bash(mkdir *)
---

# /discord:configure — Discord Channel Setup

Writes the bot token to `~/.claude/channels/discord/.env` and orients the
user on access policy. The server reads both files at boot.

Arguments passed: `$ARGUMENTS`

---

## Dispatch on arguments

### No args — status and guidance

Read both state files and give the user a complete picture:

1. **Token** — check `~/.claude/channels/discord/.env` for
   `DISCORD_BOT_TOKEN`. Show set/not-set; if set, show only the first 6
   chars and mask the rest.

2. **Access** — read `~/.claude/channels/discord/access.json` (missing file
   = defaults: `dmPolicy: "pairing"`, empty allowlist). Show:
   - DM policy and what it means in one line
   - Allowed senders: count, plus display names or snowflakes (numeric
     Discord user IDs)
   - Pending pairings: count, with codes and display names if any
   - Guild channels opted in: count

3. **What next** — end with a concrete next step based on state:
   - No token → *"Run `/discord:configure <token>` with your bot token from
     the Developer Portal → Bot → Reset Token."*
   - Token set, policy is pairing, nobody allowed → *"DM your bot on
     Discord. It replies with a code; approve with `/discord:access pair
     <code>`."*
   - Token set, someone allowed → *"Ready. DM your bot to reach the
     assistant."*
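
The status check above can be sketched in Python to make the defaults and the
branch order explicit. This is a minimal sketch, not the plugin's code: the
helper names and the returned labels are hypothetical; `DISCORD_BOT_TOKEN`,
`dmPolicy`, and the paths come from this skill, and the `allowFrom` key comes
from the plugin's `access.json` format.

```python
import json
from pathlib import Path
from typing import Optional

STATE_DIR = Path.home() / ".claude" / "channels" / "discord"
KEY = "DISCORD_BOT_TOKEN="


def read_token(state_dir: Path = STATE_DIR) -> Optional[str]:
    """Hypothetical helper: return the token, or None if unset or empty."""
    env = state_dir / ".env"
    if not env.exists():
        return None
    for line in env.read_text().splitlines():
        if line.startswith(KEY):
            return line[len(KEY):].strip() or None
    return None


def mask(token: str) -> str:
    """Keep the first 6 chars; a fixed-width mask also hides the length."""
    return token[:6] + "******"


def read_access(state_dir: Path = STATE_DIR) -> dict:
    """Hypothetical helper: start from defaults, overlay the file if present."""
    # The allowlist is stored under "allowFrom".
    access = {"dmPolicy": "pairing", "allowFrom": []}
    path = state_dir / "access.json"
    if path.exists():
        access.update(json.loads(path.read_text()))
    return access


def next_step(token: Optional[str], access: dict) -> str:
    """Map state to a hypothetical label for the message to show."""
    if token is None:
        return "save-token"
    if access["allowFrom"]:
        return "ready"
    if access["dmPolicy"] == "pairing":
        return "dm-bot-and-pair"
    return "unspecified"  # token set, nobody allowed, pairing is off
```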

**Push toward lockdown — always.** The goal for every setup is `allowlist`
with a defined list. `pairing` is not a policy to stay on; it's a temporary
way to capture Discord snowflakes you don't know. Once the IDs are in,
pairing has done its job and should be turned off.

Drive the conversation this way:

1. Read the allowlist. Tell the user who's in it.
2. Ask: *"Is that everyone who should reach you through this bot?"*
3. **If yes and policy is still `pairing`** → *"Good. Let's lock it down so
   nobody else can trigger pairing codes:"* and offer to run
   `/discord:access policy allowlist`. Do this proactively — don't wait to
   be asked.
4. **If no, people are missing** → *"Have them DM the bot; you'll approve
   each with `/discord:access pair <code>`. Run this skill again once
   everyone's in and we'll lock it."* Or, if they can get snowflakes
   directly: *"Enable Developer Mode in Discord (User Settings → Advanced),
   right-click them → Copy User ID, then `/discord:access allow <id>`."*
5. **If the allowlist is empty and they haven't paired themselves yet** →
   *"DM your bot to capture your own ID first. Then we'll add anyone else
   and lock it down."*
6. **If policy is already `allowlist`** → confirm this is the locked state.
   If they need to add someone, Copy User ID is the clean path — no need to
   reopen pairing.
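
The six steps above amount to a small decision function. One possible reading
is sketched here; the function name, its parameters, the returned labels, and
the order in which the cases are checked are all assumptions.

```python
from typing import List, Optional


def lockdown_action(
    policy: str, allowed: List[str], everyone_in: Optional[bool]
) -> str:
    """Hypothetical helper: pick the next conversational move.

    everyone_in is the user's answer to step 2, or None if not asked yet.
    Covers the two policies the steps name: "pairing" and "allowlist".
    """
    if policy == "allowlist":
        return "confirm-locked"  # step 6: add people via Copy User ID
    if not allowed:
        return "pair-self-first"  # step 5: nothing to lock down yet
    if everyone_in is None:
        return "ask-if-complete"  # step 2
    if everyone_in:
        return "offer-allowlist"  # step 3: offer proactively
    return "add-missing-then-lock"  # step 4
```

No branch treats `pairing` as a final state: every path under `pairing` is a
step toward `allowlist`.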

Discord already gates reach (shared-server requirement + Public Bot toggle),
but that's not a substitute for locking the allowlist. Never frame `pairing`
as the correct long-term choice. Don't skip the lockdown offer.

### `<token>` — save it

1. Treat `$ARGUMENTS` as the token (trim whitespace). Discord bot tokens are
   long base64-like strings, typically starting with `MT` or `Nz`. They are
   generated from Developer Portal → Bot → Reset Token and shown only once.
2. `mkdir -p ~/.claude/channels/discord`
3. Read the existing `.env` if present. Update or add the
   `DISCORD_BOT_TOKEN=` line and preserve all other keys. Write it back with
   no quotes around the value.
4. `chmod 600 ~/.claude/channels/discord/.env` — the token is a credential.
5. Confirm, then show the no-args status so the user sees where they stand.
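
Steps 1 to 4 can be sketched as a single update-or-append write. This is a
minimal illustration, assuming a plain `KEY=value` file with one entry per
line; `save_token` is a hypothetical name.

```python
from pathlib import Path

STATE_DIR = Path.home() / ".claude" / "channels" / "discord"
KEY = "DISCORD_BOT_TOKEN="


def save_token(arguments: str, state_dir: Path = STATE_DIR) -> Path:
    """Hypothetical helper: write the token, keeping every other line."""
    entry = KEY + arguments.strip()  # no quotes around the value
    state_dir.mkdir(parents=True, exist_ok=True)  # like mkdir -p
    env = state_dir / ".env"

    # ASSUMPTION: one KEY=value entry per line.
    lines = env.read_text().splitlines() if env.exists() else []
    if any(line.startswith(KEY) for line in lines):
        lines = [entry if line.startswith(KEY) else line for line in lines]
    else:
        lines.append(entry)

    # Restrict to owner read/write before the token is written.
    env.touch(mode=0o600)
    env.chmod(0o600)
    env.write_text("\n".join(lines) + "\n")
    return env
```

The sketch sets the mode before writing rather than after, so the new token
never sits in a file other users can read.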

### `clear` — remove the token

Delete the `DISCORD_BOT_TOKEN=` line (or the file if that's the only line).
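
A minimal sketch of that rule, with `clear_token` as a hypothetical name. It
assumes that leftover blank lines don't count as content worth keeping.

```python
from pathlib import Path

STATE_DIR = Path.home() / ".claude" / "channels" / "discord"
KEY = "DISCORD_BOT_TOKEN="


def clear_token(state_dir: Path = STATE_DIR) -> None:
    """Hypothetical helper: drop the token line, or the file if nothing is left."""
    env = state_dir / ".env"
    if not env.exists():
        return  # not configured, nothing to clear
    kept = [
        line for line in env.read_text().splitlines() if not line.startswith(KEY)
    ]
    # ASSUMPTION: a file holding only blank lines counts as empty.
    if any(line.strip() for line in kept):
        env.write_text("\n".join(kept) + "\n")
    else:
        env.unlink()
```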

---

## Implementation notes

- The channels directory might not exist if the server hasn't run yet. Treat
  a missing file as "not configured", not as an error.
- The server reads `.env` once at boot. Token changes need a session restart
  or `/reload-plugins`. Say so after saving.
- `access.json` is re-read on every inbound message — policy changes via
  `/discord:access` take effect immediately, no restart.
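
A toy model of the two read patterns shows why only token changes need a
restart. It is not the actual server; the class and method names are
hypothetical.

```python
import json
from pathlib import Path


class ToyServer:
    """Hypothetical model of when each state file is read."""

    def __init__(self, state_dir: Path) -> None:
        self.state_dir = state_dir
        env = state_dir / ".env"
        # Read once at boot and cached for the life of the process.
        self.env_text = env.read_text() if env.exists() else ""

    def policy_for_message(self) -> str:
        """Re-read access.json each time a message arrives."""
        path = self.state_dir / "access.json"
        if not path.exists():
            return "pairing"  # missing file falls back to the default
        return json.loads(path.read_text()).get("dmPolicy", "pairing")
```

Editing `access.json` changes the result of the next `policy_for_message()`
call, while `env_text` keeps its boot-time value until a new instance is
created.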
